---
name: budget-impact
description: Analyze the financial impact of a decision on budget, burn rate, and runway
---

Use the financial-analyst subagent to analyze the budget impact of: $ARGUMENTS

Provide a comprehensive analysis that covers:
1. Total cost (one-time and recurring)
2. Impact on monthly burn rate
3. Change in runway (in months)
4. ROI analysis, if applicable
5. Alternative options to consider
6. Risk factors
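
The arithmetic behind items 1 to 4 could look roughly like the minimal sketch below. It assumes a constant net monthly burn, a one-time cost paid up front from cash, a 12-month default horizon, and simple (undiscounted) ROI. The function `budget_impact`, its parameters, and all figures are hypothetical and are not part of the financial-analyst subagent.

```python
def budget_impact(cash, monthly_burn, one_time, recurring,
                  horizon_months=12, expected_gain=None):
    """Hypothetical helper: estimate cost, burn, runway change, and ROI."""
    new_burn = monthly_burn + recurring
    # Runway is only defined here while net burn is positive.
    if monthly_burn <= 0 or new_burn <= 0:
        raise ValueError("net burn must be positive before and after")

    # Item 1: one-time cost plus recurring cost over the assumed horizon.
    total_cost = one_time + recurring * horizon_months

    # Item 3: assumes constant burn and the one-time cost paid from cash up front.
    runway_before = cash / monthly_burn
    runway_after = (cash - one_time) / new_burn

    # Item 4: simple undiscounted ROI (assumption), skipped when not applicable.
    roi = None
    if expected_gain is not None and total_cost > 0:
        roi = (expected_gain - total_cost) / total_cost

    return {
        "total_cost": total_cost,
        "new_monthly_burn": new_burn,  # Item 2: burn rises by the recurring cost.
        "runway_change_months": runway_after - runway_before,
        "roi": roi,
    }


# Illustrative figures only, not real company data.
result = budget_impact(cash=1_200_000, monthly_burn=100_000,
                       one_time=100_000, recurring=10_000,
                       expected_gain=330_000)
print(result["runway_change_months"])  # -2.0
```

The expected gain does not offset burn in this sketch, so the runway figure is conservative when the decision also brings in revenue.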

Format the response with clearly labeled sections and specific numbers. End with a final recommendation.