---
name: slash-command-test
description: Example of how a slash command works
---

Reverse the order of the words in the following sentence: $ARGUMENTS
