---
name: strategic-brief
description: Generate a comprehensive strategic brief by coordinating analysis from both financial and talent perspectives
---

Create a strategic brief on: $ARGUMENTS

Coordinate with the financial-analyst and recruiter subagents to produce a brief with the following sections:

## Executive Summary
- Key recommendation (1-2 sentences)
- Impact on critical metrics

## Financial Analysis (via financial-analyst)
- Required cost or investment
- Return on investment (ROI) and payback period
- Impact on runway and burn rate
- Financial risks and how to mitigate them
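The ROI, payback, burn rate, and runway figures in this section are easier to compare when they share one set of definitions. The following is a minimal sketch of one way to compute them, assuming constant monthly cash flows, benefits that start immediately, and no discounting. The function names, parameters, and input values are hypothetical placeholders, not company data or the financial-analyst's actual method.

```python
from typing import NamedTuple, Optional


class FinancialImpact(NamedTuple):
    roi: float                       # net gain divided by total cost over the horizon
    payback_months: Optional[float]  # None if the upfront cost is never recovered
    burn_after: float                # net monthly burn once the initiative is running
    runway_before: Optional[float]   # months; None if not burning cash
    runway_after: Optional[float]    # months; None if not burning cash


def runway_months(cash: float, net_burn: float) -> Optional[float]:
    """Hypothetical helper: months of cash left at a constant net burn."""
    return max(cash, 0.0) / net_burn if net_burn > 0 else None


def financial_impact(
    cash: float,
    net_burn: float,
    upfront_cost: float,
    monthly_cost: float,
    monthly_benefit: float,
    horizon_months: int,
) -> FinancialImpact:
    """Hypothetical model. Assumes flat monthly flows and no discounting."""
    total_cost = upfront_cost + monthly_cost * horizon_months
    if total_cost <= 0:
        raise ValueError("total cost must be positive to compute ROI")

    total_benefit = monthly_benefit * horizon_months
    net_monthly = monthly_benefit - monthly_cost

    # A positive net monthly gain pays back the upfront cost and lowers burn.
    payback = upfront_cost / net_monthly if net_monthly > 0 else None
    burn_after = net_burn - net_monthly

    return FinancialImpact(
        roi=(total_benefit - total_cost) / total_cost,
        payback_months=payback,
        burn_after=burn_after,
        runway_before=runway_months(cash, net_burn),
        # The upfront cost is assumed to leave the cash balance on day one.
        runway_after=runway_months(cash - upfront_cost, burn_after),
    )


# Placeholder inputs for illustration only.
impact = financial_impact(
    cash=6_000_000,
    net_burn=500_000,
    upfront_cost=300_000,
    monthly_cost=50_000,
    monthly_benefit=100_000,
    horizon_months=24,
)
print(f"ROI {impact.roi:.0%}, payback {impact.payback_months:.1f} months")
# ROI 60%, payback 6.0 months
print(f"Runway {impact.runway_before:.1f} -> {impact.runway_after:.1f} months")
# Runway 12.0 -> 12.7 months
```

ROI depends on the chosen horizon, so state the horizon alongside the figure. If benefits ramp up gradually, this flat model understates the payback period and overstates the runway.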

## Talent Perspective (via recruiter)
- Required team capabilities
- Hiring implications
- Retention considerations
- Competitive talent landscape

## Strategic Recommendation
- Recommended action plan
- Success metrics
- Timeline and milestones
- Risk mitigation strategies

## Alternative Options
- At least two alternatives to the recommended action plan
- Pros and cons of each alternative

Format the brief for a board-level presentation, with clearly labeled sections and insights backed by data.