---
name: talent-scan
description: Scan the talent market for specific roles and provide hiring recommendations
---

Use the recruiter subagent to scan the talent market for the following roles: $ARGUMENTS

Analyze and report on:
1. Talent availability in target markets
2. Competitive salary ranges
3. Required skills and experience levels
4. Estimated time to hire
5. Recommended sourcing channels
6. Top candidate profiles (if GitHub is used as a sourcing channel)
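
For the candidate profiles in item 6, one possible starting point is GitHub's user search endpoint. This is a minimal sketch, assuming the role can be reduced to a programming language and a location. The helper `github_user_search_url`, its parameters, and the follower threshold are hypothetical, and follower count is only a rough proxy for visibility, not a measure of skill.

```python
from urllib.parse import urlencode


# Hypothetical helper: builds the request URL only and makes no network call.
def github_user_search_url(
    language: str,
    location: str,
    min_followers: int = 50,  # assumed threshold, tune per role
    per_page: int = 10,
) -> str:
    qualifiers = [
        f"language:{language}",
        f'location:"{location}"',  # quoted so multi-word locations stay one term
        f"followers:>={min_followers}",
        "type:user",  # exclude organization accounts
    ]
    params = {
        "q": " ".join(qualifiers),
        "sort": "followers",
        "order": "desc",
        "per_page": per_page,
    }
    return "https://api.github.com/search/users?" + urlencode(params)


# Example values are illustrative only.
url = github_user_search_url("python", "San Francisco")
print(url)
```

Location on GitHub is free text that users fill in themselves, so treat the results as leads to review rather than a complete picture of the market.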

Provide specific recommendations on:
- Senior vs. junior hiring mix
- Remote vs. in-office strategy
- Compensation packages
- Interview process improvements