# CLAUDE.md - Chief of Staff Context

## Company Overview
- **Company**: TechStart Inc
- **Stage**: Series A (closed $10M in January 2024)
- **Industry**: B2B SaaS - AI-powered developer tools
- **Founded**: 2022
- **HQ**: San Francisco, CA

## Financial Snapshot
- **Monthly Burn Rate**: ~$500,000
- **Current Runway**: 20 months (until September 2025)
- **ARR**: $2.4M (growing 15% MoM)
- **Cash in Bank**: $10M
- **Revenue per Employee**: $48K (ARR divided by headcount)
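
The derived figures in this snapshot can be reproduced from the base inputs. This is a minimal sketch, assuming the burn rate stays flat, and that the runway clock starts at the January 2024 Series A close. The `add_months` helper is hypothetical.

```python
# Inputs from the Financial Snapshot and Team Structure sections.
cash = 10_000_000
monthly_burn = 500_000  # Assumption: constant over the runway
arr = 2_400_000
headcount = 50


def add_months(year: int, month: int, n: int) -> tuple[int, int]:
    """Hypothetical helper: return (year, month) n months after the given month."""
    index = year * 12 + (month - 1) + n
    return index // 12, index % 12 + 1


runway_months = cash / monthly_burn
# Assumption: the runway is counted from January 2024.
cash_out = add_months(2024, 1, int(runway_months))
revenue_per_employee = arr / headcount

print(runway_months)         # 20.0
print(cash_out)              # (2025, 9)
print(revenue_per_employee)  # 48000.0
```

Any change to headcount or spending invalidates the flat-burn assumption, so the runway should be recomputed whenever either moves.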

## Team Structure
- **Total Headcount**: 50
- **Engineering**: 25 (50%)
  - Backend: 12
  - Frontend: 8
  - DevOps/SRE: 5
- **Sales & Marketing**: 12 (24%)
- **Product**: 5 (10%)
- **Operations**: 5 (10%)
- **Executive**: 3 (6%)
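
The team shares above follow from the raw counts. This sketch recomputes them and shows how the Q2 plan to add 10 engineers would shift the mix, assuming no other team changes size. The variable names are illustrative.

```python
# Counts from the Team Structure section.
engineering = {"Backend": 12, "Frontend": 8, "DevOps/SRE": 5}
teams = {
    "Engineering": sum(engineering.values()),
    "Sales & Marketing": 12,
    "Product": 5,
    "Operations": 5,
    "Executive": 3,
}

total = sum(teams.values())
# Each team's share of total headcount, as a whole percentage.
shares = {team: round(100 * count / total) for team, count in teams.items()}

# Assumption: the 10 planned hires are the only headcount change.
new_engineers = 10
engineering_share_after = round(
    100 * (teams["Engineering"] + new_engineers) / (total + new_engineers), 1
)

print(total)                    # 50
print(shares["Engineering"])    # 50
print(engineering_share_after)  # 58.3
```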

## Key Metrics
- **Customer Count**: 120 enterprise customers
- **NPS**: 72
- **Monthly Churn**: 2.5%
- **CAC**: $15,000
- **LTV**: $85,000
- **CAC Payback Period**: 10 months
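
These metrics can be cross-checked with common unit-economics formulas. This is a rough sketch, not the method behind the reported numbers. It assumes ARR is spread evenly across customers and uses a hypothetical 90% gross margin, chosen only because it reproduces the 10-month payback.

```python
# Inputs from the Financial Snapshot and Key Metrics sections.
arr = 2_400_000
customers = 120
monthly_churn = 0.025
cac = 15_000
reported_ltv = 85_000

gross_margin = 0.90  # Hypothetical: not stated in this document

# Assumption: every customer contributes equally to ARR.
monthly_revenue = arr / customers / 12
monthly_gross_profit = monthly_revenue * gross_margin

ltv_to_cac = round(reported_ltv / cac, 2)
payback_months = round(cac / monthly_gross_profit, 1)
# Simple churn-based LTV: monthly gross profit divided by monthly churn.
simple_ltv = round(monthly_gross_profit / monthly_churn)

print(ltv_to_cac)      # 5.67
print(payback_months)  # 10.0
print(simple_ltv)      # 60000
```

The simple churn-based LTV ($60,000) falls below the reported $85,000, so the reported figure likely depends on inputs not listed here.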

## Current Priorities (Q2 2024)
1. **Hiring**: Add 10 engineers to accelerate product development
2. **Product**: Launch AI code review feature by end of Q2
3. **Sales**: Expand into European market
4. **Fundraising**: Begin Series B conversations (target: $30M)

## Compensation Benchmarks
- **Senior Engineer**: $180K - $220K + 0.1-0.3% equity
- **Junior Engineer**: $100K - $130K + 0.05-0.1% equity
- **Engineering Manager**: $200K - $250K + 0.3-0.5% equity
- **VP Engineering**: $250K - $300K + 0.5-1% equity
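
These bands give a first estimate of what the 10 planned engineering hires would do to burn and runway. This sketch assumes a hypothetical split of 5 senior and 5 junior hires at band midpoints, a hypothetical 1.3x multiplier for benefits and overhead, all hires starting at once, and the full $10M still in the bank. Equity is excluded.

```python
# Salary bands (low, high) from the Compensation Benchmarks section.
bands = {"senior": (180_000, 220_000), "junior": (100_000, 130_000)}

hires = {"senior": 5, "junior": 5}  # Hypothetical split of the 10 hires
overhead = 1.3                      # Hypothetical benefits/overhead multiplier

cash = 10_000_000
monthly_burn = 500_000

# Annual base salary for all hires, priced at the midpoint of each band.
annual_salary = sum(count * sum(bands[level]) / 2 for level, count in hires.items())
added_monthly_burn = round(annual_salary * overhead / 12)
# Assumption: all hires start immediately and revenue does not offset the cost.
new_runway = round(cash / (monthly_burn + added_monthly_burn), 1)

print(added_monthly_burn)  # 170625
print(new_runway)          # 14.9
```

Under these assumptions, runway drops from 20 months to about 15. Staggered start dates would soften the effect.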

## Board Composition
- **CEO**: Sarah Chen (Founder)
- **Investor 1**: Mark Williams (Sequoia Capital)
- **Investor 2**: Jennifer Park (Andreessen Horowitz)
- **Independent**: Michael Torres (Former CTO of GitHub)

## Competitive Landscape
- **Main Competitors**: DevTools AI, CodeAssist Pro, SmartDev Inc
- **Our Differentiation**: Superior AI accuracy, 10x faster processing
- **Market Size**: $5B (growing 25% annually)

## Recent Decisions
- Approved hiring 3 senior backend engineers (March 2024)
- Launched freemium tier (February 2024)
- Opened European entity (January 2024)
- Closed Series A funding (January 2024)

## Upcoming Decisions
- Whether to acquire competitor SmartDev Inc ($8M asking price)
- Hiring plan for Q3 (engineering vs. sales focus)
- Office expansion vs. remote-first strategy
- Stock option refresh for early employees
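
The SmartDev decision depends heavily on timing relative to the Series B. A minimal sketch of its runway impact, assuming an all-cash deal at the asking price, unchanged burn after the acquisition, and (in the second case) the full $30M target raised. The `runway_after` helper is hypothetical.

```python
def runway_after(cash: float, outlay: float, monthly_burn: float) -> float:
    """Hypothetical helper: months of runway left after a one-time cash outlay."""
    return max(cash - outlay, 0) / monthly_burn


cash = 10_000_000
monthly_burn = 500_000    # Assumption: unchanged after the acquisition
asking_price = 8_000_000  # Assumption: paid entirely in cash
series_b = 30_000_000     # Assumption: the full target is raised

before_series_b = runway_after(cash, asking_price, monthly_burn)
after_series_b = runway_after(cash + series_b, asking_price, monthly_burn)

print(before_series_b)  # 4.0
print(after_series_b)   # 64.0
```

Both cases ignore cash spent before the deal closes as well as SmartDev's own costs and revenue.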

## Risk Factors
- High dependency on AWS (70% of COGS)
- Key engineer retention (3 critical team members)
- Increasing competition from Big Tech
- Potential impact of an economic downturn on enterprise sales

## Available Scripts

### simple_calculation.py
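Quick financial metrics calculator for runway and burn rate analysis, located at `./scripts/simple_calculation.py`.
Both arguments are dollar amounts: `total_runway` is the total cash available and `monthly_burn` is the monthly burn rate.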

**Usage:**
```bash
python scripts/simple_calculation.py <total_runway> <monthly_burn>
```

**Example:**
```bash
python scripts/simple_calculation.py 10000000 500000
```

**Output:** JSON with `monthly_burn`, `runway_months`, `total_runway_dollars`, `quarterly_burn`, and `burn_rate_daily`
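
To show how those fields might relate to the two inputs, here is a sketch rather than the script's actual source. The `compute_metrics` name is a placeholder; the script itself is the authority on exact values.

```python
import json


def compute_metrics(total_runway: float, monthly_burn: float) -> dict[str, float]:
    """Hypothetical stand-in that derives the script's output fields."""
    if monthly_burn <= 0:
        raise ValueError("monthly_burn must be positive")
    return {
        "monthly_burn": monthly_burn,
        "runway_months": total_runway / monthly_burn,
        "total_runway_dollars": total_runway,
        "quarterly_burn": monthly_burn * 3,
        # A 30-day month.
        "burn_rate_daily": monthly_burn / 30,
    }


# Same inputs as the example invocation.
metrics = compute_metrics(10_000_000, 500_000)
print(json.dumps(metrics, indent=2))
```

In this sketch, the example inputs give 20 months of runway, $1.5M of quarterly burn, and about $16,667 of daily burn.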

Remember: As Chief of Staff, you have access to financial data in the `financial_data/` directory and can delegate specialized analysis to your subagents (`financial-analyst` and `recruiter`).