# Chief of Staff Agent Architecture

```mermaid
graph TD
    User[User] --> Chief[Chief of Staff Agent]
    Chief --> Memory[CLAUDE.md]
    Chief --> FinData[financial_data/]
    Chief --> Tools
    Chief --> Commands[Slash Commands]
    Chief --> Styles[Output Styles]
    Chief --> Hooks[Hooks]

    Tools --> Task[Task Tool]
    Task --> FA[Financial Analyst]
    Task --> Recruiter[Recruiter]

    FA --> Scripts1[Python Scripts]
    Recruiter --> Scripts2[Python Scripts]

    style Chief fill:#f9f,stroke:#333,stroke-width:3px
    style Task fill:#bbf,stroke:#333,stroke-width:2px
    style FA fill:#bfb,stroke:#333,stroke-width:2px
    style Recruiter fill:#bfb,stroke:#333,stroke-width:2px
```
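
The delegation branch of this diagram (Task Tool to subagent to scripts) can be modeled with a minimal sketch in plain Python. It does not use the Claude Agent SDK: the `Subagent` and `TaskTool` classes and their methods are hypothetical, and the scripts are stubbed as lambdas. The two subagent roles and `hiring_impact.py` come from this document, and `talent_scorer.py` is the recruiter subagent's candidate-scoring script in the cookbook.

```python
from dataclasses import dataclass
from typing import Callable, Dict, Iterable


@dataclass
class Subagent:
    """Hypothetical model of a subagent that owns its own scripts."""

    name: str
    scripts: Dict[str, Callable[[str], str]]

    def run(self, script: str, request: str) -> str:
        # In this sketch, a subagent can only execute scripts registered to it.
        if script not in self.scripts:
            raise ValueError(f"{self.name} has no script {script!r}")
        return self.scripts[script](request)


class TaskTool:
    """Hypothetical stand-in for the Task tool: routes work by agent name."""

    def __init__(self, subagents: Iterable[Subagent]) -> None:
        self._subagents = {agent.name: agent for agent in subagents}

    def delegate(self, agent: str, script: str, request: str) -> str:
        if agent not in self._subagents:
            raise ValueError(f"unknown subagent {agent!r}")
        return self._subagents[agent].run(script, request)


# Stub scripts.
task = TaskTool([
    Subagent("Financial Analyst",
             {"hiring_impact.py": lambda req: f"budget analysis: {req}"}),
    Subagent("Recruiter",
             {"talent_scorer.py": lambda req: f"candidate scores: {req}"}),
])

print(task.delegate("Financial Analyst", "hiring_impact.py", "5 engineers"))
# prints "budget analysis: 5 engineers"
```

Giving each subagent a separate script table mirrors the distinct `Scripts1` and `Scripts2` nodes: in this sketch, asking the Recruiter to run `hiring_impact.py` raises an error instead of crossing into the analyst's tooling.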

## Expected Agent Communication Flow

```mermaid
sequenceDiagram
    participant User
    participant Chief as Chief of Staff
    participant Task as Task Tool
    participant FA as Financial Analyst
    participant Scripts as Python Scripts
    participant Hooks as Post-Write Hook
    User->>Chief: /budget-impact hiring 5 engineers
    Chief->>Chief: Expand slash command
    Chief->>Task: Delegate financial analysis
    Task->>FA: Analyze hiring impact
    FA->>Scripts: Execute hiring_impact.py
    Scripts-->>FA: Return analysis results
    FA->>FA: Generate report
    FA-->>Task: Return findings
    Task-->>Chief: Subagent results
    Chief->>Chief: Write report to disk
    Chief->>Hooks: Trigger post-write hook
    Hooks->>Hooks: Log to audit trail
    Chief-->>User: Executive summary
```
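
The sequence above can be traced with a small simulation in which each participant is a plain function. This is a sketch of the ordering only, not the SDK's API or the real `hiring_impact.py` logic. The command template, the cost per hire, the function names, the file names (`report.md`, `audit.jsonl`), and the JSON Lines audit format are all assumptions made for illustration.

```python
import json
import re
import tempfile
from datetime import datetime, timezone
from pathlib import Path
from typing import Callable, Dict

# Assumed prompt template for the slash command.
COMMANDS = {"/budget-impact": "Analyze the budget impact of: {args}"}
# Placeholder value, not real financial data.
PLACEHOLDER_COST_PER_HIRE = 100_000


def expand_command(message: str) -> str:
    """Split off the command name and fill its template with the arguments."""
    name, _, args = message.partition(" ")
    return COMMANDS[name].format(args=args)


def hiring_impact(prompt: str) -> Dict[str, int]:
    """Hypothetical stub for hiring_impact.py: first number is the headcount."""
    match = re.search(r"\d+", prompt)
    if match is None:
        raise ValueError("no headcount found in prompt")
    headcount = int(match.group())
    return {"headcount": headcount,
            "annual_cost": headcount * PLACEHOLDER_COST_PER_HIRE}


def financial_analyst(prompt: str) -> str:
    """Run the script and turn its results into report text."""
    result = hiring_impact(prompt)
    return f"{result['headcount']} hires add {result['annual_cost']:,} per year"


def task_tool(subagent: Callable[[str], str], prompt: str) -> str:
    """Forward the prompt to a subagent and relay its findings."""
    return subagent(prompt)


def post_write_hook(written: Path, audit_log: Path) -> None:
    """Append one JSON line per write (assumed audit format)."""
    entry = {"file": written.name,
             "time": datetime.now(timezone.utc).isoformat()}
    with audit_log.open("a", encoding="utf-8") as log:
        log.write(json.dumps(entry) + "\n")


def chief_of_staff(message: str, workdir: Path) -> str:
    """Follow the diagram: expand, delegate, write, audit, summarize."""
    findings = task_tool(financial_analyst, expand_command(message))
    report = workdir / "report.md"  # hypothetical file name
    report.write_text(findings, encoding="utf-8")
    post_write_hook(report, workdir / "audit.jsonl")  # hypothetical file name
    return f"Executive summary: {findings}"


with tempfile.TemporaryDirectory() as tmp:
    print(chief_of_staff("/budget-impact hiring 5 engineers", Path(tmp)))
    # prints "Executive summary: 5 hires add 500,000 per year"
```

The hook runs only after the write completes and returns nothing to the caller, matching the diagram, where the Post-Write Hook sends no message back to the Chief of Staff.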
