# Q2 2024 Financial Forecast Report
**TechStart Inc - Chief of Staff Analysis**
*Report Date: September 12, 2025*

## Executive Summary
TechStart Inc holds a strong financial position in Q2 2024, with $10M in cash and 20 months of runway. Burn is steady at $500K per month, and revenue is growing 15% month over month.

## Current Financial Position (as of Q2 2024)

### Cash & Runway
- **Cash in Bank**: $10,000,000
- **Monthly Burn Rate**: $500,000
- **Daily Burn Rate**: $16,667
- **Current Runway**: 20 months (until September 2025)
- **Quarterly Burn**: $1,500,000
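
The burn and runway figures follow from the cash balance and monthly burn. A minimal sketch, assuming a flat burn rate and a 30-day month.

```python
CASH = 10_000_000
MONTHLY_BURN = 500_000

runway_months = CASH / MONTHLY_BURN
daily_burn = MONTHLY_BURN / 30  # Assumption: 30-day month
quarterly_burn = MONTHLY_BURN * 3

print(f"Runway: {runway_months:.0f} months")          # Runway: 20 months
print(f"Daily burn: ${daily_burn:,.0f}")              # Daily burn: $16,667
print(f"Quarterly burn: ${quarterly_burn:,}")         # Quarterly burn: $1,500,000
```

The runway length depends only on cash and burn.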

### Revenue Metrics
- **Annual Recurring Revenue (ARR)**: $2,400,000
- **Monthly Growth Rate**: 15%
- **Revenue per Employee**: $48,000
- **Customer Count**: 120 enterprise customers
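
These metrics imply a few derived values and an end-of-quarter ARR. A rough sketch, assuming revenue per employee is measured on ARR, the $2.4M ARR is the start-of-quarter figure, and 15% growth compounds every month; all variable names are illustrative.

```python
ARR = 2_400_000
MONTHLY_GROWTH = 0.15
REVENUE_PER_EMPLOYEE = 48_000
CUSTOMERS = 120

mrr = ARR / 12  # Monthly recurring revenue
arr_per_customer = ARR / CUSTOMERS
# Assumption: revenue per employee is ARR divided by headcount
implied_headcount = ARR / REVENUE_PER_EMPLOYEE
# Assumption: ARR is the start-of-quarter value and growth compounds for 3 months
end_of_quarter_arr = ARR * (1 + MONTHLY_GROWTH) ** 3

print(f"MRR: ${mrr:,.0f}")                                # MRR: $200,000
print(f"ARR per customer: ${arr_per_customer:,.0f}")      # ARR per customer: $20,000
print(f"Implied headcount: {implied_headcount:.0f}")      # Implied headcount: 50
print(f"End-of-quarter ARR: ${end_of_quarter_arr:,.0f}")  # End-of-quarter ARR: $3,650,100
```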

## Q2 2024 Projections

### Cash Flow Forecast
| Month | Starting Cash | Monthly Burn | Revenue Growth (MoM) | Ending Cash |
|-------|---------------|--------------|----------------------|-------------|
| Apr 2024 | $10,000,000 | $500,000 | +15% | $9,500,000 |
| May 2024 | $9,500,000 | $500,000 | +15% | $9,000,000 |
| Jun 2024 | $9,000,000 | $500,000 | +15% | $8,500,000 |
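
The table holds burn flat, so revenue growth does not affect ending cash. A minimal sketch that reproduces the table and adds one alternative scenario, assuming the $500,000 is net burn at a $200,000 MRR baseline (ARR / 12), costs stay fixed, and new revenue is collected in cash the same month; `project_cash` is a hypothetical helper.

```python
def project_cash(
    cash: float, burn: float, months: int, base_mrr: float = 0.0, growth: float = 0.0
) -> list[int]:
    """Hypothetical helper: return ending cash for each month."""
    endings = []
    mrr = base_mrr
    for _ in range(months):
        mrr *= 1 + growth
        # Assumption: revenue above the baseline reduces net burn dollar for dollar
        cash -= burn - (mrr - base_mrr)
        endings.append(round(cash))
    return endings


# Flat burn, as in the table
flat = project_cash(10_000_000, 500_000, 3)
# Alternative: 15% monthly growth on an assumed $200,000 MRR offsets burn
offset = project_cash(10_000_000, 500_000, 3, base_mrr=200_000, growth=0.15)

print(flat)    # [9500000, 9000000, 8500000]
print(offset)  # [9530000, 9094500, 8698675]
```

Under these assumptions the flat-burn forecast is the conservative case, by about $199,000 at the end of June.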

### Key Financial Ratios
- **CAC/LTV Ratio**: 0.18 (healthy; below the 0.3 threshold)
- **CAC Payback Period**: 10 months
- **Monthly Churn**: 2.5%
- **Gross Revenue Retention**: 97.5%
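
The ratios can be cross-checked. A sketch using the CAC ($15,000) and LTV ($85,000) listed in the agent's CLAUDE.md, and a common simplified definition of customer lifetime as 1 / monthly churn.

```python
MONTHLY_CHURN = 0.025
CAC = 15_000
LTV = 85_000
HEALTHY_THRESHOLD = 0.3

# Assumption: constant churn, so expected lifetime is its reciprocal
lifetime_months = 1 / MONTHLY_CHURN
cac_ltv = CAC / LTV
# Monthly retention compounded over 12 months
annual_retention = (1 - MONTHLY_CHURN) ** 12

print(f"Lifetime: {lifetime_months:.0f} months")    # Lifetime: 40 months
print(f"CAC/LTV: {cac_ltv:.2f}")                    # CAC/LTV: 0.18
print(f"Annual retention: {annual_retention:.1%}")  # Annual retention: 73.8%
print(cac_ltv < HEALTHY_THRESHOLD)                  # True
```

The ratio of 0.18 matches the reported value and is under 0.3.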

## Strategic Initiatives Impact

### Planned Hiring (10 Engineers)
- **Additional Monthly Cost**: ~$150,000
- **Revised Burn Rate**: $650,000/month
- **Adjusted Runway**: 15.4 months (hiring only, excluding European expansion)
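
The adjusted runway divides current cash by the revised burn. A minimal sketch of how runway varies with the number of hires, assuming the ~$150,000 splits evenly across the 10 engineers and all hires start in the first month; `runway_with_hires` is a hypothetical helper.

```python
CASH = 10_000_000
BASE_BURN = 500_000
COST_PER_ENGINEER = 150_000 / 10  # Assumption: even split, $15,000 per month each


def runway_with_hires(hires: int) -> float:
    """Hypothetical helper: months of runway if all hires start immediately."""
    return CASH / (BASE_BURN + hires * COST_PER_ENGINEER)


for hires in (0, 5, 10):
    print(f"{hires} hires: {runway_with_hires(hires):.1f} months")
# 0 hires: 20.0 months
# 5 hires: 17.4 months
# 10 hires: 15.4 months
```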

### European Expansion
- **Setup Costs**: ~$200,000 (one-time)
- **Ongoing Operations**: ~$50,000/month additional
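
A one-time cost reduces the cash balance, while an ongoing cost raises the burn rate. A minimal sketch of the runway impact of the expansion alone and combined with the planned hiring, assuming both initiatives start immediately and bring no offsetting revenue; `runway` is a hypothetical helper.

```python
CASH = 10_000_000
BASE_BURN = 500_000
HIRING_MONTHLY = 150_000
EUROPE_SETUP = 200_000
EUROPE_MONTHLY = 50_000


def runway(one_time: float, extra_monthly: float) -> float:
    """Hypothetical helper: months of runway after one-time and recurring costs."""
    # Assumption: costs start immediately, with no offsetting revenue
    return (CASH - one_time) / (BASE_BURN + extra_monthly)


europe_only = runway(EUROPE_SETUP, EUROPE_MONTHLY)
combined = runway(EUROPE_SETUP, EUROPE_MONTHLY + HIRING_MONTHLY)

print(f"Europe only: {europe_only:.1f} months")   # Europe only: 17.8 months
print(f"Europe + hiring: {combined:.1f} months")  # Europe + hiring: 14.0 months
```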

## Series B Fundraising Timeline
- **Target Amount**: $30,000,000
- **Recommended Timing**: Begin conversations in Q3 2024
- **Runway Buffer**: Maintain 12+ months of runway after the round closes
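
The 12-month buffer translates into a ceiling on post-raise burn. A rough sketch, assuming the full $30,000,000 closes at the end of December 2024 (a hypothetical date, nine months after April 1) and that hiring and European expansion both run from April; variable names are illustrative.

```python
CASH = 10_000_000
RAISE = 30_000_000
BUFFER_MONTHS = 12

# Assumption: base burn plus hiring plus European operations, all from April 2024
monthly_burn = 500_000 + 150_000 + 50_000
europe_setup = 200_000
months_to_close = 9  # Assumption: hypothetical close at the end of December 2024

cash_at_close = CASH - europe_setup - months_to_close * monthly_burn
cash_after_raise = cash_at_close + RAISE
# Highest flat burn that still leaves the target buffer on the day of closing
max_burn = cash_after_raise / BUFFER_MONTHS

print(f"Cash at close: ${cash_at_close:,}")        # Cash at close: $3,500,000
print(f"Cash after raise: ${cash_after_raise:,}")  # Cash after raise: $33,500,000
print(f"Max monthly burn: ${max_burn:,.0f}")       # Max monthly burn: $2,791,667
```

In this scenario only five months of runway remain just before the close, so a slip in the fundraising timeline is a tighter constraint than the post-raise buffer.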

## Risk Assessment

### High-Priority Risks
1. **AWS Dependency**: 70% of COGS is tied to a single provider
2. **Key Personnel Risk**: 3 critical engineers require retention packages
3. **Market Competition**: Big Tech companies are entering the market

### Mitigation Strategies
- Diversify cloud providers (reduce AWS from 70% to under 50% of COGS)
- Implement an equity refresh program for key employees
- Accelerate product development to maintain competitive advantage
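
The AWS target implies a minimum share of current AWS spend to migrate. A minimal sketch, assuming the 50% target is measured against COGS and migration is cost-neutral (total COGS unchanged); variable names are illustrative.

```python
CURRENT_SHARE = 0.70  # AWS share of COGS today
TARGET_SHARE = 0.50   # Assumption: target is also a share of COGS

# Assumption: migrated workloads cost the same elsewhere, so total COGS is fixed.
# Solve CURRENT_SHARE * (1 - f) = TARGET_SHARE for the migrated fraction f.
fraction_to_migrate = (CURRENT_SHARE - TARGET_SHARE) / CURRENT_SHARE

print(f"Migrate more than {fraction_to_migrate:.1%} of AWS spend")
# Migrate more than 28.6% of AWS spend
```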

## Recommendations

### Immediate Actions (Q2 2024)
1. **Accelerate Hiring**: Front-load engineering hires to maximize development time
2. **Revenue Optimization**: Focus on enterprise expansion (higher LTV)
3. **Cost Management**: Implement quarterly budget reviews

### Medium-Term Strategy (Q3-Q4 2024)
1. **Series B Preparation**: Begin investor conversations by July 2024
2. **Market Expansion**: Validate European demand before major investment
3. **Product Development**: Prioritize AI code review feature completion

## Financial Health Score: 8.5/10
- **Strengths**: Strong runway, growing ARR, healthy unit economics
- **Areas for Improvement**: AWS dependency, competitive positioning

---
*This report was generated using current financial data and company metrics. For detailed analysis or specific scenarios, consult with the financial-analyst agent.*