# Budget Impact Analysis: Hiring 3 Senior Engineers

**Date**: December 4, 2024
**Analysis Type**: Comprehensive Financial Impact Assessment
**Decision**: Hiring 3 Senior Backend Engineers
**Prepared By**: Chief of Staff, TechStart Inc

---

## Executive Summary

**RECOMMENDATION: CONDITIONAL APPROVAL WITH STAGGERED APPROACH**

Hiring 3 senior engineers is financially viable and strategically sound. With $10M in cash reserves and sustained 15% MoM revenue growth, the company reaches approximate break-even in November 2024 (5 months post-hire, net burn of $6,706) and turns cash flow positive in December 2024. To manage risk, we recommend staggering the hires behind milestone-based gates.

| Metric | Current | Post-Hiring | Impact |
|--------|---------|-------------|--------|
| Monthly Gross Burn | $525K | $590K | +$65K (12.4%) |
| Monthly Net Burn | $235K | $300K | +$65K (27.7%) |
| Cash Runway | 42.6 months | 32.9 months | -9.7 months |
| Break-Even Timeline | - | November 2024 | 5 months |

---

## 1. Total Cost Analysis

### One-Time Costs (Per Engineer)
| Item | Cost |
|------|------|
| Recruiting Fee | $30,000 |
| Onboarding Cost | $5,000 |
| Equipment & Setup | $8,000 |
| **Total per Engineer** | **$43,000** |

**Total One-Time Investment (3 Engineers): $129,000**

### Recurring Costs (Per Engineer, Annual)
| Item | Cost |
|------|------|
| Base Salary | $200,000 |
| Benefits & Taxes (30%) | $60,000 |
| Equity Value (0.2% @ $10M) | $20,000 |
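| **Annual Fully Loaded (incl. equity)** | **$280,000** |
| **Annual Cash Cost (excl. equity)** | **$260,000** |
| **Monthly Cash Cost (excl. equity)** | **$21,667** |

**Total Recurring Cash Costs (3 Engineers, excl. equity):**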
- Annual: $780,000
- Monthly: $65,000

### First Year Total Investment: $909,000
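
The totals above can be reproduced with a minimal sketch. Variable names are hypothetical, and it assumes equity is treated as a non-cash cost, which is the reading under which the $780,000 and $65,000 figures add up.

```python
# Inputs from the cost tables; variable names are hypothetical.
HIRES = 3
one_time_each = 30_000 + 5_000 + 8_000  # recruiting + onboarding + equipment
salary = 200_000
benefits = salary * 30 // 100           # benefits and taxes at 30%
equity = 20_000                         # assumption: non-cash, excluded from burn

annual_cash_each = salary + benefits
annual_loaded_each = annual_cash_each + equity

one_time_total = HIRES * one_time_each
annual_cash_total = HIRES * annual_cash_each
monthly_cash_total = annual_cash_total / 12
first_year_total = one_time_total + annual_cash_total

print(f"One-time:     ${one_time_total:,}")          # $129,000
print(f"Annual cash:  ${annual_cash_total:,}")       # $780,000
print(f"Monthly cash: ${monthly_cash_total:,.0f}")   # $65,000
print(f"First year:   ${first_year_total:,}")        # $909,000
```

Counting the equity grants as well would add $60,000 to the first-year figure.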

---

## 2. Burn Rate Impact

### Current State (June 2024)
- Monthly Gross Burn: $525,000
- Monthly Revenue: $290,000
- Net Burn Rate: $235,000
- Headcount: 53

### Post-Hiring State
- Monthly Gross Burn: $590,000 (+$65,000)
- Monthly Revenue: $290,000 (initial)
- Net Burn Rate: $300,000 (+$65,000)
- Headcount: 56 (+3)

### Impact Metrics
| Metric | Value |
|--------|-------|
| Gross Burn Increase | 12.4% |
| Net Burn Increase | 27.7% |
| Quarterly Burn Increase | $195,000 |
| Annual Burn Increase | $780,000 |

**Monthly Gross Burn per Employee:**
- Jan 2024: $10,000/employee (45 employees)
- Jun 2024: $9,906/employee (53 employees)
- Post-hire: $10,536/employee (56 employees)

Per-employee burn rises about 6% from June 2024 and stays within about 5% of the January 2024 level, indicating controlled growth.
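
The same $65,000 produces two different percentage increases because net burn starts from a smaller base. A short sketch of that arithmetic, with hypothetical variable names and revenue assumed flat at the June 2024 level:

```python
# June 2024 inputs from this section; names are hypothetical.
revenue = 290_000        # assumption: unchanged immediately after hiring
gross_before = 525_000
added_cost = 65_000
gross_after = gross_before + added_cost

net_before = gross_before - revenue
net_after = gross_after - revenue

gross_increase = added_cost / gross_before
net_increase = added_cost / net_before

# Per-employee figures divide gross burn by headcount.
per_head_before = gross_before / 53
per_head_after = gross_after / 56

print(f"Gross burn increase: {gross_increase:.1%}")  # 12.4%
print(f"Net burn increase:   {net_increase:.1%}")    # 27.7%
print(f"Per employee: ${per_head_before:,.0f} to ${per_head_after:,.0f}")
```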

---

## 3. Runway Analysis

### Current Runway (Net Burn Basis)
- Cash in Bank: $10,000,000
- Current Net Burn: $235,000/month
- **Current Runway: 42.6 months** (until June 2028)

### Post-Hiring Runway (Conservative - No Revenue Growth)
- Remaining Cash: $9,871,000 (after one-time costs)
- New Net Burn: $300,000/month
- **New Runway: 32.9 months** (until September 2027)
- **Runway Reduction: 9.7 months (23%)**
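
Both runway figures follow from dividing cash by net burn. A minimal sketch, assuming burn and revenue stay constant (the `runway_months` helper is hypothetical):

```python
def runway_months(cash: float, net_burn: float) -> float:
    """Hypothetical helper: months of cash left at a constant net burn."""
    if net_burn <= 0:
        raise ValueError("runway is undefined when the company is not burning cash")
    return cash / net_burn


current = runway_months(10_000_000, 235_000)
# One-time hiring costs come out of cash before the higher burn applies.
post_hire = runway_months(10_000_000 - 129_000, 300_000)
reduction = (current - post_hire) / current

print(f"Current:   {current:.1f} months")    # 42.6 months
print(f"Post-hire: {post_hire:.1f} months")  # 32.9 months
print(f"Reduction: {reduction:.0%}")         # 23%
```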

### Post-Hiring Runway (With 15% MoM Revenue Growth)

| Month | Revenue | Net Burn | Ending Cash Balance |
|-------|---------|----------|---------------------|
| Jul 2024 | $333,500 | $256,500 | $9,614,500 |
| Aug 2024 | $383,525 | $206,475 | $9,408,025 |
| Sep 2024 | $441,054 | $148,946 | $9,259,079 |
| Oct 2024 | $507,212 | $82,788 | $9,176,291 |
| Nov 2024 | $583,294 | $6,706 | $9,169,585 |
| **Dec 2024** | **$670,788** | **-$80,788** | **$9,250,373** |

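**Break-Even Point: approximately November 2024 (5 months post-hire); first cash-flow-positive month is December 2024**

From December 2024 onward, revenue exceeds gross burn and runway is no longer limited by cash, provided gross burn holds at $590,000/month.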
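
The monthly projection can be sketched as a simple loop. It assumes gross burn stays at $590,000, all three hires are on payroll from July 2024, and revenue is rounded to whole dollars each month; the `project` function is hypothetical.

```python
def project(cash, revenue, gross_burn, growth, months):
    """Hypothetical helper: return (month, revenue, net burn, ending cash) rows."""
    rows = []
    for month in months:
        revenue = round(revenue * (1 + growth))  # assumption: whole-dollar rounding
        net_burn = gross_burn - revenue          # negative means cash is generated
        cash -= net_burn
        rows.append((month, revenue, net_burn, cash))
    return rows


months = ["Jul 2024", "Aug 2024", "Sep 2024", "Oct 2024", "Nov 2024", "Dec 2024"]
# Assumption: gross burn is flat at $590,000 for the whole period.
rows = project(9_871_000, 290_000, 590_000, 0.15, months)

for month, revenue, net_burn, cash in rows:
    print(f"{month}  {revenue:>9,}  {net_burn:>9,}  {cash:>11,}")

first_positive = next(month for month, _, net_burn, _ in rows if net_burn < 0)
print(first_positive)  # Dec 2024
```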

---

## 4. ROI Analysis

### Engineering Capacity Impact
- Current Engineering Team: 25 engineers
- New Team Size: 28 engineers
- Capacity Increase: 12%
- Senior Productivity Multiplier: 1.5x vs junior
- **Effective Capacity Increase: ~18%**
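
The ~18% figure appears to count each existing engineer at the junior baseline of 1.0. A rough sketch of how the estimate moves if the current team is more senior; the function name and the 1.25 team average are hypothetical.

```python
def capacity_gain(new_hires, hire_weight, team_size, team_weight):
    """Hypothetical helper: added capacity as a share of existing capacity."""
    return (new_hires * hire_weight) / (team_size * team_weight)


headcount_only = capacity_gain(3, 1.0, 25, 1.0)
junior_baseline = capacity_gain(3, 1.5, 25, 1.0)
# Assumption: 1.25 is an illustrative average for a mixed-seniority team.
mixed_team = capacity_gain(3, 1.5, 25, 1.25)

print(f"{headcount_only:.1%}")   # 12.0%
print(f"{junior_baseline:.1%}")  # 18.0%
print(f"{mixed_team:.1%}")       # 14.4%
```

The more senior the existing team, the closer the gain sits to the 12% headcount increase.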

### Revenue Impact Scenarios

**Scenario A: Accelerated Product Development**
- Feature velocity: 3 to 4 major features/quarter (+33%)
- Revenue impact: +$12,000/month
- Annual Revenue Lift: $144,000

**Scenario B: Technical Debt Reduction**
- A 20% reduction in technical debt enables 10-20% faster future development
- Long-term Revenue Impact: $300K+ annually

**Scenario C: Quality Improvements**
- Monthly churn reduction: 2.5% to 2.0%
- At $2.4M ARR: $144,000 of ARR retained annually (0.5 points x $2.4M x 12 months)
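
A minimal sketch of the arithmetic behind Scenarios A and C. It assumes the churn rates are monthly and that ARR stays flat at $2.4M with no compounding; variable names are hypothetical.

```python
# Scenario A: a flat monthly revenue lift, annualized.
scenario_a = 12_000 * 12

# Scenario C. Assumption: churn rates are monthly and ARR is held at $2.4M.
arr = 2_400_000
churn_before, churn_after = 0.025, 0.020
retained_per_month = arr * (churn_before - churn_after)
scenario_c = retained_per_month * 12

print(f"Scenario A: ${scenario_a:,}")      # $144,000
print(f"Scenario C: ${scenario_c:,.0f}")   # $144,000
```

If the churn rates were annual instead, Scenario C would be worth $12,000 a year.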

### Payback Period Analysis
| Case | Annual Impact | Payback Period |
|------|--------------|----------------|
| Conservative (A only) | $144K | 6.3 years |
| Moderate (A + C) | $288K | 3.2 years |
| Optimistic (All) | $444K | 2.0 years |
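
The sketch below takes the annual impact for each case from the table above and also compares it with the $780,000 annual cash cost; names are hypothetical.

```python
FIRST_YEAR_INVESTMENT = 909_000
RECURRING_ANNUAL = 780_000

# Annual impact per case, from the payback table above.
cases = {"Conservative": 144_000, "Moderate": 288_000, "Optimistic": 444_000}

results = {}
for name, impact in cases.items():
    payback_years = FIRST_YEAR_INVESTMENT / impact
    shortfall = RECURRING_ANNUAL - impact  # recurring cost left uncovered each year
    results[name] = (impact, payback_years, shortfall)
    print(f"{name}: ${impact:,}, {payback_years:.1f} years, shortfall ${shortfall:,}")
```

The shortfall is positive in every case, which suggests the financial case rests on overall revenue growth more than on these three lifts alone.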

### Productivity Metrics
- Engineering Cost per $1 ARR: $0.54 to $0.61 (13% increase)
- Revenue per Employee ($2.4M ARR basis): $45,283 to $42,857 (5% initial decrease)
- At Break-Even: $104,166 revenue/employee (130% improvement)

---

## 5. Alternative Options Analysis

### Option A: Staggered Hiring (RECOMMENDED)
**Approach:** Hire 1 engineer/month over 3 months

| Factor | Impact |
|--------|--------|
| One-time costs | Spread to $43K/month |
| Initial burn increase | $22K/month (vs $65K) |
| Integration quality | Higher |
| Risk profile | Lower |
| Cash savings (2 mo) | $43K |

**Recommendation Score: 9/10** - Best risk-adjusted approach

### Option B: Contractors vs Full-Time

| Factor | Full-Time | Contractors |
|--------|-----------|-------------|
| Monthly Cost | $65,000 | $72,000 |
| One-Time Costs | $129,000 | $0 |
| Equity Dilution | 0.6% | 0% |
| First 6 Months | $519,000 | $432,000 |
| First 12 Months | $909,000 | $864,000 |

**Recommendation Score: 6/10** - Good for short-term only
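
To put a number on "short-term", this sketch finds the month in which full-time hires become cheaper on a cumulative cash basis. It assumes both monthly rates stay fixed and ignores equity; the function names are hypothetical.

```python
from itertools import count


def full_time_cost(months: int) -> int:
    """Hypothetical helper: one-time costs plus monthly cash cost."""
    return 129_000 + 65_000 * months


def contractor_cost(months: int) -> int:
    """Hypothetical helper: monthly fees only, no one-time costs."""
    return 72_000 * months


# Assumption: rates are fixed and equity dilution is ignored.
crossover = next(m for m in count(1) if full_time_cost(m) < contractor_cost(m))
print(crossover)  # 19
```

The $7,000 monthly premium takes about 18.4 months to offset the $129,000 in one-time costs.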

### Option C: Mixed Seniority (2 Senior + 2 Junior)

| Factor | 3 Senior | 2 Sr + 2 Jr |
|--------|----------|-------------|
| Monthly Cost | $65,000 | $64,168 |
| Headcount | 3 | 4 |
| Effective Capacity | 3.0 FTE | 2.6 FTE |
| Pipeline Building | No | Yes |

**Recommendation Score: 7/10** - Good for sustainable team building

### Option D: Offshore/Nearshore Team

| Factor | US Hiring | Offshore |
|--------|-----------|----------|
| Monthly Cost | $65,000 | $35,000 |
| Annual Savings | - | $360,000 |
| Execution Risk | Low | High |
| Timezone Overlap | 100% | 40-60% |

**Recommendation Score: 7/10** - Strong financial case, higher execution risk

### Cost-Benefit Summary

| Option | Monthly Cost | 12-Mo Total | Runway Impact | Velocity | Risk |
|--------|--------------|-------------|---------------|----------|------|
| 3 Senior (US) | $65K | $909K | -9.7 mo | 100% | Medium |
| Staggered | $65K* | $909K | -7.2 mo | 85%** | Low |
| Contractors | $72K | $864K | -10.8 mo | 90% | Medium |
| 2 Sr + 2 Jr | $64K | $899K | -9.5 mo | 87% | Low |
| Offshore | $35K | $505K | -4.2 mo | 80% | High |

*Averaged over 3 months | **First 6 months, ramps to 100%
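
Runway impact can be recomputed for every option on one basis. This sketch assumes no revenue growth, infers one-time costs for the mixed and offshore options from their 12-month totals, and treats staggering as a single $43,000 deferral; names are hypothetical.

```python
CASH = 10_000_000
NET_BURN = 235_000
baseline = CASH / NET_BURN

# option: (steady monthly cost, one-time cost, cost avoided during ramp-up)
# Assumption: the mixed and offshore one-time costs are the 12-month total
# minus 12 months of recurring cost.
options = {
    "3 Senior (US)": (65_000, 129_000, 0),
    "Staggered": (65_000, 129_000, 43_000),
    "Contractors": (72_000, 0, 0),
    "2 Sr + 2 Jr": (64_168, 129_000, 0),
    "Offshore": (35_000, 85_000, 0),
}

impact = {}
for name, (monthly, one_time, avoided) in options.items():
    runway = (CASH - one_time + avoided) / (NET_BURN + monthly)
    impact[name] = runway - baseline  # negative means shorter runway
    print(f"{name}: {impact[name]:.2f} months")
```

On this basis the steady monthly cost drives most of the difference between options.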

---

## 6. Risk Factors

### Financial Risks

**Risk 1: Fundraising Pressure (Impact: HIGH, Probability: 40%)**
- If runway drops below 12 months, Series B becomes urgent rather than strategic
- **Mitigation:** Begin Series B conversations now; establish $2M credit line

**Risk 2: Revenue Growth Stalls (Impact: HIGH, Probability: 35%)**
- 10% MoM growth delays break-even from Nov 2024 to Mar 2025
- **Mitigation:** Tie hiring to revenue milestones; monthly reviews

**Risk 3: Economic Downturn (Impact: CRITICAL, Probability: 30%)**
- Enterprise budget freezes could reduce growth to 5% or less
- **Mitigation:** Diversify customer base; maintain $8M minimum cash
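
Risks 2 and 3 both come down to the growth rate. A rough sensitivity sketch, assuming constant growth from the June 2024 baseline, flat $590,000 gross burn, and all three hires on payroll from July 2024 (the `break_even` function is hypothetical):

```python
import calendar


def break_even(growth, revenue=290_000, gross_burn=590_000, cash=9_871_000):
    """Hypothetical helper: months until revenue covers burn, and the cash low point."""
    if growth <= 0:
        raise ValueError("revenue never catches up without positive growth")
    months = 0
    while True:
        months += 1
        revenue *= 1 + growth  # assumption: constant monthly growth
        if revenue >= gross_burn:
            return months, cash
        cash -= gross_burn - revenue


def month_label(months_after_june_2024):
    """Convert an offset from June 2024 into (year, month number)."""
    years, index = divmod(5 + months_after_june_2024, 12)  # June is index 5
    return 2024 + years, index + 1


for growth in (0.15, 0.12, 0.10, 0.05):
    months, low_point = break_even(growth)
    year, month = month_label(months)
    print(f"{growth:.0%}: {calendar.month_abbr[month]} {year}, low ${low_point:,.0f}")
```

Under these assumptions, 5% growth takes cash down to roughly $7.6M, below the $8M minimum.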

### Operational Risks

**Risk 4: Management Bandwidth (Impact: MEDIUM, Probability: 60%)**
- A single VP of Engineering (VPE) managing 28 engineers creates scaling challenges
- **Mitigation:** Hire an Engineering Manager before or alongside the new engineers

**Risk 5: Integration Issues (Impact: MEDIUM, Probability: 30%)**
- 3 simultaneous senior hires can disrupt team dynamics
- **Mitigation:** Stagger start dates; structured onboarding program

**Risk 6: Hiring Timeline Slips (Impact: LOW, Probability: 65%)**
- Senior hiring typically takes 8-12 weeks
- **Mitigation:** Engage multiple recruiting agencies; competitive packages

### Market Risks

**Risk 7: Competitor Acceleration (Impact: MEDIUM, Probability: 40%)**
- DevTools AI or CodeAssist Pro could launch competing features
- **Mitigation:** Focus on differentiated features; maintain R&D flexibility

**Risk 8: Key Engineer Attrition (Impact: HIGH, Probability: 20%)**
- Loss of critical team members negates new hire value
- **Mitigation:** Stock option refresh; stay interviews; documentation

### Risk Mitigation Dashboard

| Risk Category | Overall Level | Priority Actions | Owner |
|---------------|--------------|------------------|-------|
| Financial | MEDIUM-HIGH | Revenue tracking, Series B prep | CFO |
| Operational | MEDIUM | Management hiring, onboarding | VPE |
| Market | MEDIUM | Competitive analysis, retention | CEO/VPE |

---

## 7. Final Recommendation

### Decision: PROCEED with STAGGERED APPROACH and MILESTONE GATES

### Must-Have Conditions
1. **Revenue Validation:** July & August 2024 growth >12% MoM
2. **Management Infrastructure:** Hire Engineering Manager by August 2024
3. **Financial Safeguards:** Maintain minimum $8M cash balance
4. **Retention Program:** Complete stock refresh for critical engineers

### Implementation Timeline

**Phase 1: Preparation (Weeks 1-2)**
- Finalize job descriptions and compensation
- Engage recruiting partners
- Build onboarding curriculum
- Begin Series B fundraising prep

**Phase 2: First Hire (Weeks 3-10)**
- Target start: August 15, 2024
- Focus: Technical architecture
- Gate: Validate 15% MoM revenue continues

**Phase 3: Second Hire (Weeks 11-14)**
- Target start: September 15, 2024
- Focus: Feature development
- Gate: Engineer #1 fully productive

**Phase 4: Third Hire (Weeks 15-18)**
- Target start: October 15, 2024
- Focus: Code quality/tech debt
- Gate: Revenue exceeds $550K/month (the 15% MoM projection shows $507K in October and $583K in November, so this start date may slip)

### Success Metrics

**Financial (Monthly Review):**
- Net burn rate: <$300K/month by Dec 2024
- Revenue growth: >12% MoM minimum
- Cash runway: >15 months always
- Burn multiple (net burn / net new ARR): <2.0
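
For the monthly review, the burn multiple check might look like the sketch below, using the projected July 2024 figures. It assumes ARR is approximated as monthly revenue times 12, which overstates ARR if some revenue is non-recurring; the function name is hypothetical.

```python
def burn_multiple(net_burn: float, revenue_prev: float, revenue_now: float) -> float:
    """Hypothetical helper: cash burned per dollar of net new ARR in one month."""
    # Assumption: ARR is approximated as monthly revenue x 12.
    net_new_arr = (revenue_now - revenue_prev) * 12
    if net_new_arr <= 0:
        return float("inf")  # no ARR added, so any burn fails the target
    return net_burn / net_new_arr


july = burn_multiple(net_burn=256_500, revenue_prev=290_000, revenue_now=333_500)
print(f"{july:.2f}")  # 0.49
```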

**Engineering (Bi-Weekly Review):**
- Feature delivery: 4+ major features/quarter
- Code quality: 20% bug rate reduction by Q4
- Velocity: 15% increase in story points
- Tech debt: 10% reduction by Q4

### Decision Framework

**GO if:**
- July/Aug revenue growth >12% MoM
- Engineering Manager hired
- Series B conversations initiated
- Key engineer retention secured
- Cash remains >$9M

**PAUSE if:**
- Revenue growth <10% for 2 consecutive months
- Cash runway falls below 15 months
- Major customer churn (>5% single month)

**ABORT if:**
- Revenue growth turns negative
- Cash runway falls below 12 months
- Critical engineer resignation
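
The framework can be sketched as an ordered check. The precedence (ABORT, then PAUSE, then GO), the `HOLD` result for months that match none of the three, and all names are assumptions for illustration.

```python
from dataclasses import dataclass


@dataclass
class Status:
    """Hypothetical monthly snapshot of the gate inputs."""
    growth: tuple[float, float]  # last two months of MoM growth, oldest first
    runway_months: float
    cash: float
    monthly_churn: float
    manager_hired: bool
    series_b_started: bool
    retention_secured: bool
    critical_resignation: bool


def decide(s: Status) -> str:
    # Assumption: the most severe matching outcome wins.
    if s.growth[-1] < 0 or s.runway_months < 12 or s.critical_resignation:
        return "ABORT"
    if all(g < 0.10 for g in s.growth) or s.runway_months < 15 or s.monthly_churn > 0.05:
        return "PAUSE"
    if (
        all(g > 0.12 for g in s.growth)
        and s.manager_hired
        and s.series_b_started
        and s.retention_secured
        and s.cash > 9_000_000
    ):
        return "GO"
    return "HOLD"  # assumption: no listed outcome applies, so review again


# Illustrative inputs, not reported results.
on_plan = Status((0.15, 0.15), 32.9, 9_408_025, 0.025, True, True, True, False)
print(decide(on_plan))  # GO
```

Two months at 11% growth would return `HOLD`: too low for GO, not low enough for PAUSE.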

---

## Expected Outcomes by Quarter

### Q3 2024 (Jul-Sep)
- 2 of 3 engineers hired and ramping
- Monthly burn: $550K-570K
- Revenue: $333K to $441K/month
- Runway: 18-19 months
- Feature velocity: +10%

### Q4 2024 (Oct-Dec)
- All 3 engineers fully productive
- Monthly burn: $590K
- Revenue: $507K to $671K/month
- **Break-even achieved: November 2024**
- Feature velocity: +25%

### Q1 2025 (Jan-Mar)
- Cash flow positive
- Revenue: $771K to $1.02M/month ($12.2M ARR)
- Series B close: $30M at $120M valuation
- Runway: Not cash-limited (self-sustaining while revenue exceeds gross burn)

---

## Immediate Action Items

### This Week
1. CEO: review and approve recommendation
2. CFO: confirm Q2 revenue numbers and growth rate
3. VPE: draft Engineering Manager job description
4. CEO: begin Series B outreach to 5 target firms

### Next Week
1. Post senior engineer job descriptions
2. Engage 2 recruiting firms
3. Schedule all-hands to announce hiring plans
4. Establish monthly financial review cadence

### Within 30 Days
1. Hire Engineering Manager
2. Complete stock refresh for critical engineers
3. Close first senior engineer candidate
4. Complete 3 Series B partner meetings

---

## Key Takeaways for Leadership

1. **Financially Viable:** With $10M cash and 15% MoM growth, break-even by November 2024
2. **Timing is Critical:** Market opportunity exists now; waiting risks competitive position
3. **Risk is Manageable:** Staggered approach with milestone gates contains downside
4. **Revenue Growth is Key:** 15% MoM growth is the critical success factor
5. **Management Matters:** Engineering Manager hire is essential before scaling
6. **Series B is Non-Negotiable:** Begin fundraising NOW while runway is strong
7. **Consider the Alternative:** 2 senior + 2 junior offers similar cost and more headcount, at lower effective capacity (2.6 vs 3.0 FTE)

---

**Analysis Completed By:** Chief of Staff Financial Analysis Team
**Data Sources:** hiring_costs.csv, burn_rate.csv, revenue_forecast.json
**Next Review:** After July 2024 revenue close
